Chapter 01

Foreword

The AI imperative: why the time to act is now

92% of companies plan to invest in generative AI (GenAI) over the next three years, yet only 1% believe their investments have reached full maturity.

Investment alone won't get you to maturity.

The good news? You're not alone. Working alongside industry leaders like Cox Automotive, Thomson Reuters, and NBIM, Anthropic has developed a proven three-step approach to driving enterprise AI transformation at scale:

  • Lay the foundation: Organizations begin by building a solid AI foundation that includes strategy development, stakeholder alignment, and governance.
  • Launch a pilot: Next, enterprises launch carefully selected pilots that demonstrate value quickly while building expertise.
  • Scale impact: Finally, successful pilots scale across the business through structured rollout programs and centers of excellence.

In this guide, we'll walk through how to implement these three steps and, in the process, show you how to:

  • Identify high-impact use cases specific to your industry
  • Build effective business cases that secure cross-functional support
  • Drive AI upskilling and adoption across your organization

We'll also share how teams at Anthropic deploy AI across functions, from engineering and legal to marketing and HR.

Let's dive in.