Chapter 03

Step 2: Launch a pilot

Successful pilots deliver quick wins while building organizational capability. Choose projects carefully, showcase cross-functional potential, and learn rigorously from every experiment.

Choose initial projects carefully

We suggest selecting one or two initial projects that demonstrate AI's value while building organizational capability. These pilots should span different business functions to showcase AI's versatility. For example, an internal chatbot might answer common IT and support questions and reduce help desk burden, while a coding agent like Claude Code could accelerate software development and improve code quality across multiple business units.

When choosing your pilot projects, follow these two critical guidelines:

  • Evaluate potential pilots against clear ROI: Assess business impact in specific terms such as cost reduction or time savings, then weigh it against technical feasibility, user receptivity or process disruption, and resource requirements, including both technology costs and implementation effort.
  • Prioritize projects where failure creates minimal business disruption: Avoid customer-facing applications and mission-critical processes for initial pilots, regardless of their potential value.
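
The two guidelines above can be combined into a simple screen: treat disruption risk as a hard filter, then rank what remains by expected ROI. The following is a minimal sketch, assuming a first-year ROI of (benefit minus cost) divided by cost, with benefit discounted by 0-to-1 estimates of feasibility and user receptivity. That formula, the field and function names, and every number are hypothetical placeholders to replace with your own estimates.

```python
from dataclasses import dataclass


@dataclass
class Candidate:
    """A hypothetical pilot proposal; all fields are your own estimates."""
    name: str
    hours_saved_per_year: float
    hourly_cost: float
    tech_cost: float
    implementation_cost: float
    feasibility: float  # 0 to 1: likelihood it works technically
    receptivity: float  # 0 to 1: share of the savings users will realize
    customer_facing: bool = False
    mission_critical: bool = False


def expected_roi(c: Candidate) -> float:
    """Assumed formula: discounted first-year benefit minus cost, over cost."""
    benefit = c.hours_saved_per_year * c.hourly_cost * c.feasibility * c.receptivity
    cost = c.tech_cost + c.implementation_cost
    return (benefit - cost) / cost


def shortlist(candidates: list[Candidate], limit: int = 2) -> list[Candidate]:
    """Drop high-disruption projects, then keep the best positive-ROI ones."""
    safe = [
        c for c in candidates
        if not (c.customer_facing or c.mission_critical) and expected_roi(c) > 0
    ]
    return sorted(safe, key=expected_roi, reverse=True)[:limit]


# Placeholder numbers for illustration only, not benchmarks.
candidates = [
    Candidate("IT help chatbot", 4000, 50, 20000, 40000, 0.9, 0.8),
    Candidate("Coding agent", 6000, 80, 60000, 30000, 0.8, 0.75),
    Candidate("Customer support bot", 10000, 40, 50000, 30000, 0.9, 0.9,
              customer_facing=True),
]

for c in shortlist(candidates):
    print(f"{c.name}: {expected_roi(c):.0%}")
# Coding agent: 220%
# IT help chatbot: 140%
```

The customer support bot has the highest expected ROI of the three, yet it never reaches the shortlist. Because disruption risk is a filter rather than a weighted score, a large projected payoff cannot outweigh it.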

Once you've agreed on your pilots, structure each team with clear roles and dedicated time commitments rather than treating AI as an additional responsibility for already-stretched staff. Assign the following roles:

  • A pilot lead who owns outcomes and coordinates across functions
  • Technical staff who handle implementation and troubleshooting
  • Business users who provide domain expertise and test real-world scenarios
  • Executive sponsors who remove organizational barriers and maintain stakeholder alignment

Showcase cross-functional potential

Design pilots that reveal possibilities beyond their immediate scope. When legal teams see marketing's success with content generation, they begin imagining contract automation applications. When engineering demonstrates code review acceleration, finance envisions automated report generation. This cross-pollination of ideas drives organic expansion beyond initial implementation plans.

Create structured opportunities for cross-functional learning so that insights spread quickly across the organization, such as a monthly "AI Showcase" where pilot teams present their projects. These sessions should include live demonstrations of AI capabilities, before-and-after comparisons of work processes, and open discussion of the challenges teams encountered and the solutions they found.

Even well-designed pilots encounter obstacles. Anticipating common challenges and preparing response strategies prevents minor issues from derailing valuable initiatives. We outline several of the most prevalent below.

  • User resistance and adoption gaps emerge when team members feel threatened by AI or find new workflows disruptive. Address this by involving users early in pilot design, offering hands-on training that builds confidence rather than just explaining features, and celebrating early adopters who become internal advocates. When a team member discovers a better way to use the technology, share their insight across the organization.
  • Data quality and availability issues often surface mid-pilot when teams discover their existing data isn't structured for AI applications. Rather than pausing the pilot, use pragmatic workarounds: start with better-quality data subsets while improving broader data practices in parallel, or use AI to help clean and structure the problematic data itself.
  • Integration complexity with legacy systems frequently exceeds initial estimates. Build in technical flexibility by starting with manual handoffs between AI and existing systems if necessary, then automating connections as you prove value. Perfect integration shouldn't block initial learning.
  • Scope creep threatens pilot timelines when teams discover additional applications mid-implementation. Maintain discipline by documenting new ideas in a "next phase" backlog rather than expanding current scope. This preserves pilot timeline integrity while ensuring good ideas aren't lost.

Conduct pilot post-mortems

Once each pilot concludes, the real work of learning begins: moving beyond surface metrics to understand what unfolded and why.

Start by examining the numbers, but also evaluate qualitative evidence. These "anecdotal" proof points are often more informative than the metrics: the moments when users discovered unexpected benefits, the friction points that emerged in practice, and the workarounds teams invented when the technology didn't quite fit their workflow.
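
One way to keep the numbers and the stories together is to record each metric alongside the user accounts that explain it. This is a minimal sketch, assuming improvement is measured as percent change from a nonzero pre-pilot baseline; the record layout, metric names, values, and notes are all hypothetical.

```python
from dataclasses import dataclass, field


@dataclass
class Metric:
    """A hypothetical post-mortem entry: one number plus its user accounts."""
    name: str
    baseline: float  # assumed nonzero
    pilot: float
    lower_is_better: bool
    notes: list[str] = field(default_factory=list)

    def improvement(self) -> float:
        """Relative change from baseline, signed so positive means better."""
        if self.lower_is_better:
            delta = self.baseline - self.pilot
        else:
            delta = self.pilot - self.baseline
        return delta / self.baseline


def summarize(metrics: list[Metric]) -> list[str]:
    """One line per metric; flag any number that has no explanation yet."""
    lines = []
    for m in metrics:
        story = "; ".join(m.notes) if m.notes else "FOLLOW UP: no user accounts yet"
        lines.append(f"{m.name}: {m.improvement():+.0%} | {story}")
    return lines


# Placeholder values and notes for illustration only.
metrics = [
    Metric("Resolution time (hours)", 8.0, 6.0, True,
           ["users pasted answers into tickets by hand"]),
    Metric("Tickets closed per week", 200, 190, False),
]

for line in summarize(metrics):
    print(line)
# Resolution time (hours): +25% | users pasted answers into tickets by hand
# Tickets closed per week: -5% | FOLLOW UP: no user accounts yet
```

The first line pairs a gain with a manual workaround that the number alone would hide, and the second marks a decline that still needs a conversation with users before anyone draws conclusions.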

On the technical side, probe system reliability, integration snags, data quality surprises, and infrastructure needs that became apparent only under real-world conditions. Understanding user adoption requires detective work: why did some teams embrace the technology while others quietly resisted? What practical barriers emerged?