Chapter 05

Building an AI-first enterprise: real-world examples from Anthropic

For companies moving beyond AI experimentation and into AI-native operations, the most dramatic gains come not from isolated use cases but from reimagining entire workflows around AI capabilities. At Anthropic, we've transformed how we work by integrating Claude throughout our company operations. Teams from Engineering to People Operations use Claude and the same core agentic building blocks to build agents that work across long time horizons, manage in-depth knowledge bases, and tackle function-specific tasks.

The examples below show what becomes possible when teams have the right AI tools and the autonomy to reimagine their processes.

Engineering

Anthropic's Engineering teams use Claude Code to accelerate software development cycles, cutting out the time-intensive work of building context in unfamiliar codebases. Claude Code is their first stop for any development task, from fixing bugs to building features to running analyses.

When rotating onto new teams or working in unfamiliar code, engineers use Claude Code to quickly identify which files need to be modified and what changes are required. This eliminates hours of manual navigation and the tedious process of copying snippets into Claude.ai for context. The impact goes beyond speed and changes what engineers are willing to tackle: developers now confidently dive into unfamiliar parts of the codebase to fix bugs or investigate incidents that they would previously have delegated because building context took too long.

Revenue Operations

With Claude Code, Anthropic's Revenue Operations team completes in days work that typically takes months. One RevOps engineer built an entire Salesforce application in under a week, including an org chart solution that would typically cost hundreds of thousands annually. The same engineer created automated email systems that pull first-party usage data from Databricks to generate personalized account alerts with charts and insights. Claude Code also enabled rapid development of Slack notifications that fire when customers create new Anthropic organizations, keeping sales teams informed in real time.
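
The core of a usage-driven account alert might look like the minimal sketch below. It is not Anthropic's system: the `AccountUsage` fields, the week-over-week comparison, the 25% threshold, the addresses, and the sample rows are all assumptions for illustration. An in-memory list stands in for the Databricks query, and charts and delivery are left out.

```python
from dataclasses import dataclass
from email.message import EmailMessage
from typing import Optional


@dataclass(frozen=True)
class AccountUsage:
    """Hypothetical row shape for a weekly usage query."""
    account: str
    owner_email: str
    prior_week: int
    this_week: int


def build_alert(usage: AccountUsage, threshold: float = 0.25) -> Optional[EmailMessage]:
    """Return an alert email if usage moved by at least `threshold` (assumed 25%)."""
    if usage.prior_week == 0:
        return None  # no baseline, so a percentage change is undefined
    change = (usage.this_week - usage.prior_week) / usage.prior_week
    if abs(change) < threshold:
        return None  # small movement, not worth an email
    direction = "up" if change > 0 else "down"
    msg = EmailMessage()
    msg["To"] = usage.owner_email
    msg["Subject"] = f"{usage.account}: usage {direction} {abs(change):.0%}"
    msg.set_content(
        f"{usage.account} went from {usage.prior_week} to "
        f"{usage.this_week} requests week over week."
    )
    return msg


# Illustrative data standing in for a warehouse query result.
rows = [
    AccountUsage("Acme", "ae1@example.com", 1000, 1400),
    AccountUsage("Globex", "ae2@example.com", 800, 840),
    AccountUsage("Initech", "ae3@example.com", 500, 300),
]
alerts = [msg for msg in map(build_alert, rows) if msg is not None]
for msg in alerts:
    print(msg["To"], "|", msg["Subject"])
```

Checking the absolute change means account owners hear about drops as well as growth, while the threshold keeps routine fluctuation out of their inboxes.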

Sales

Account executives use Claude for Work daily to manage their accounts, maintaining project-based customer knowledge bases that include all meeting notes, preparation documents, and relevant research. Executive briefing documents that previously took six hours to prepare now take one hour with Claude's assistance. Claude excels at turning rough drafts into polished, executive-ready communications while maintaining the appropriate tone and messaging.

Rather than routing every question through legal teams, employees use Claude as a preliminary legal assistant to review terms of service, understand contract changes, and draft compliance responses for internal review. Routine inquiries get immediate attention, which significantly reduces legal ticket volume and frees legal teams to focus on complex negotiations.

Marketing

Marketing teams use Claude to accelerate content development across channels while maintaining brand consistency. Content creators draft blog posts, social media campaigns, and product announcements with Claude's assistance, completing in hours what previously required days of iteration. They also wrote custom instructions that encode Anthropic's voice and style guidelines so that Claude-generated content aligns with brand standards. For campaign planning, Claude quickly generates multiple creative variations, helping teams test different messaging approaches and identify what resonates with target audiences before committing resources to production.
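
One way to pair fixed brand instructions with multiple creative variations is to hold the style guide constant in the system prompt and vary only the messaging angle. The sketch below assumes the Messages API request fields (`model`, `max_tokens`, `system`, `messages`); the style rules, angles, brief, helper name, and model placeholder are hypothetical and are not Anthropic's actual guidelines or setup.

```python
# Hypothetical style rules; a real guide would be longer and brand-specific.
STYLE_GUIDE = (
    "Write in plain, direct language. "
    "Avoid hype and unsupported superlatives. "
    "Keep sentences short."
)


def variation_requests(brief: str, angles: list) -> list:
    """Hypothetical helper: build one request body per messaging angle."""
    return [
        {
            "model": "YOUR_MODEL_ID",  # placeholder, not a real model name
            "max_tokens": 500,         # assumed length budget
            "system": STYLE_GUIDE,     # identical across every variation
            "messages": [
                {
                    "role": "user",
                    "content": f"Brief: {brief}\nAngle: {angle}\nDraft a social post.",
                }
            ],
        }
        for angle in angles
    ]


drafts = variation_requests(
    "Announce a new reporting feature",
    ["time saved", "ease of setup", "team collaboration"],
)
for request in drafts:
    print(request["messages"][0]["content"].splitlines()[1])
```

The block only builds the request bodies and does not send them. Because the voice instructions never change between requests, differences among the resulting drafts are easier to attribute to the angle being tested.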

Finance

Finance teams use Claude to transform data analysis and reporting workflows. Financial analysts automate routine reporting, generating executive summaries from complex datasets, work that previously required days of manual compilation. They built custom prompts that extract key metrics from quarterly results, flag anomalies that need investigation, and draft narrative explanations of variances. Finance also partners more effectively with business units by using Claude to translate technical financial concepts into clear business language.
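
A variance workflow of this kind could be sketched as follows. This version swaps in a simple budget-versus-actual threshold check in code, then assembles a prompt asking for the narrative, whereas the team's own prompts are not shown in this chapter. The line items, figures, 10% threshold, helper names, and prompt wording are all illustrative assumptions.

```python
from dataclasses import dataclass


@dataclass(frozen=True)
class LineItem:
    """Hypothetical quarterly line item."""
    name: str
    budget: float
    actual: float


def is_anomaly(item: LineItem, threshold: float = 0.10) -> bool:
    """Flag items whose variance is at least `threshold` of budget (assumed 10%)."""
    if item.budget == 0:
        return item.actual != 0  # any unbudgeted amount deserves a look
    return abs(item.actual - item.budget) / abs(item.budget) >= threshold


def describe(item: LineItem) -> str:
    """Format one item as a line with its absolute and percentage variance."""
    variance = item.actual - item.budget
    pct = f"{variance / abs(item.budget):+.1%}" if item.budget else "unbudgeted"
    return f"- {item.name}: {variance:+,.0f} vs. budget ({pct})"


def variance_prompt(items: list) -> str:
    """Build a prompt that contains only the flagged items."""
    lines = [describe(item) for item in items if is_anomaly(item)]
    return (
        "Draft a plain-language explanation of these variances for executives. "
        "Use only the figures given and list open questions separately.\n"
        + "\n".join(lines)
    )


# Illustrative figures only.
quarter = [
    LineItem("Cloud hosting", 200_000, 250_000),
    LineItem("Travel", 50_000, 48_000),
    LineItem("Contractors", 80_000, 60_000),
]
prompt = variance_prompt(quarter)
print(prompt)
```

Computing the variances in code keeps the numbers reproducible and auditable, leaving Claude to handle the explanation.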

Human Resources

Anthropic developed Ask Claude, an internal knowledge assistant that connects to all company documentation sources through Model Context Protocol (MCP) integrations. New hires use Ask Claude during onboarding to get answers to questions they might hesitate to ask colleagues, like "What does this acronym stand for?" or "How do I get an employee verification letter?" Questions that previously required a ticket and took days to resolve are now answered in minutes, allowing HR teams to focus on strategic initiatives rather than fielding repetitive requests.
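
To show roughly how a documentation source can be exposed over MCP, the sketch below handles the protocol's `tools/list` and `tools/call` JSON-RPC methods for a single search tool. It is not Ask Claude's implementation: the `search_docs` tool, the sample documents, and the keyword-overlap ranking are assumptions, and the transport that a real server needs is omitted.

```python
import re

# Hypothetical documents standing in for a company knowledge base.
DOCS = {
    "hr/verification-letter": "Request an employee verification letter from the HR portal.",
    "glossary/mcp": "MCP stands for Model Context Protocol.",
}

# Hypothetical tool, described with a name, description, and JSON Schema input.
SEARCH_TOOL = {
    "name": "search_docs",
    "description": "Search internal documentation by keyword.",
    "inputSchema": {
        "type": "object",
        "properties": {"query": {"type": "string"}},
        "required": ["query"],
    },
}


def words(text: str) -> set:
    return set(re.findall(r"[a-z]+", text.lower()))


def search(query: str) -> list:
    """Rank documents by shared words (assumed stand-in for real retrieval)."""
    terms = words(query)
    scored = [(len(terms & words(body)), path) for path, body in DOCS.items()]
    return [path for score, path in sorted(scored, reverse=True) if score > 0]


def handle(request: dict) -> dict:
    """Answer one JSON-RPC request for the two tool methods."""
    reply = {"jsonrpc": "2.0", "id": request["id"]}
    params = request.get("params", {})
    if request["method"] == "tools/list":
        reply["result"] = {"tools": [SEARCH_TOOL]}
    elif request["method"] != "tools/call":
        reply["error"] = {"code": -32601, "message": "Method not found"}
    elif params.get("name") != SEARCH_TOOL["name"]:
        reply["error"] = {"code": -32602, "message": "Unknown tool"}
    else:
        hits = search(params["arguments"]["query"])
        content = [{"type": "text", "text": f"{p}: {DOCS[p]}"} for p in hits]
        reply["result"] = {"resultType": "complete", "content": content, "isError": False}
    return reply


response = handle({
    "jsonrpc": "2.0",
    "id": 1,
    "method": "tools/call",
    "params": {
        "name": "search_docs",
        "arguments": {"query": "employee verification letter"},
    },
})
print(response["result"]["content"])
```

Returning each document's path alongside its text lets the assistant point the new hire to the source of the answer.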

Ask Claude's impact extends beyond faster answers. Time to productivity for new hires has improved significantly: with instant access to institutional knowledge, employees can become effective contributors within their first week. For Anthropic's lean People Operations team, Ask Claude substantially reduces ticket volume, preventing burnout and freeing HR professionals for higher-value work like strategic planning and employee development. The system particularly benefits technical teams, who can debug issues and find technical documentation without waiting in IT support queues.