Chapter 04

Step 3: Scale impact

Moving from successful pilots to enterprise-wide transformation requires structured training programs, dedicated centers of excellence, and governance that scales with adoption.

Transform pilots into a launchpad for AI upskilling

Scaling success takes more than replicating what worked in a pilot; it requires building capability at every level of your organization. Treat training not as a compliance checkbox but as a strategic opportunity to upskill your workforce for an AI-augmented future.

Different audiences need very different learning journeys. For example:

  • Executives don't need to master prompt engineering; they need the strategic context to make sound investment decisions and understand competitive implications.
  • Managers occupy the critical middle ground, so their training should help them translate strategy into daily practice.
  • Power users (your AI champions) need deep technical training that covers advanced features, the nuances of prompt engineering, and sophisticated troubleshooting.

Don't overlook experiential learning. Hackathons inject energy and experimentation into what could otherwise feel like mandatory corporate training. When teams compete to solve real business problems with AI, they learn by doing and build an enthusiasm that top-down mandates rarely produce.

You can also create certification programs that validate competency and motivate continued growth. Design multi-level credentials that run from foundational literacy to advanced practitioner status, and require candidates to demonstrate proficiency in real-world assessments, since multiple-choice tests show recall rather than applied skill.

Establish centers of excellence

Create specialized teams, or centers of excellence, dedicated to sustaining and expanding AI capabilities. These teams:

  • Develop implementation best practices across functions, ensuring consistent approaches and knowledge sharing.
  • Provide technical support and troubleshooting when users run into problems.
  • Experiment systematically with new use cases.

Structure centers of excellence with clear accountability and cross-functional representation that prevents siloed thinking. Include:

  • Technical architects who understand system integration and data flows.
  • Domain experts from each major function who translate business needs into AI opportunities.
  • Data scientists who optimize model performance and identify emerging capabilities.

Measure and amplify success across the organization

Pilot wins deliver little if they stay isolated. Turn individual successes into enterprise momentum by measuring impact systematically and sharing results that inspire broader adoption.

Develop an ROI framework that captures value beyond simple cost savings. Financial impact matters: track hard savings from reduced headcount needs, vendor costs, or operational expenses, plus productivity gains measured in time saved and additional output. Strategic benefits are equally important, including faster time-to-market for new products, better decisions from improved data analysis, and higher employee satisfaction from eliminating tedious work.
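
One way to make such a framework concrete is a per-use-case scorecard. The minimal sketch below assumes the common definition of ROI as net benefit divided by cost, computed over one year. The `UseCase` class, its field names, the `realization` discount (the share of saved hours that turns into useful work), and every number are hypothetical; substitute the definitions your finance team accepts.

```python
from dataclasses import dataclass, field


@dataclass
class UseCase:
    """Hypothetical annual scorecard for one AI use case."""
    name: str
    annual_cost: float          # assumed to cover licenses, integration, training
    hard_savings: float         # headcount needs, vendor and operational costs
    hours_saved: float          # productivity gain: time saved
    hourly_rate: float          # assumed fully loaded cost of one working hour
    output_value: float = 0.0   # productivity gain: value of additional output
    realization: float = 0.5    # assumption: half of saved time becomes useful work
    strategic: dict = field(default_factory=dict)  # reported, not monetized

    def financial_benefit(self) -> float:
        # Discount saved time so that idle hours are not counted as value.
        time_value = self.hours_saved * self.hourly_rate * self.realization
        return self.hard_savings + time_value + self.output_value

    def roi(self) -> float:
        # ROI = (benefit - cost) / cost, returned as a fraction.
        if self.annual_cost <= 0:
            raise ValueError("annual_cost must be positive")
        return (self.financial_benefit() - self.annual_cost) / self.annual_cost


# Illustrative inputs only, not real results.
example = UseCase(
    name="Proposal drafting",
    annual_cost=100_000,
    hard_savings=80_000,
    hours_saved=2_000,
    hourly_rate=50,
    output_value=20_000,
    strategic={"employee satisfaction": "up since last survey"},
)
print(f"{example.name}: ROI {example.roi():.0%}")  # Proposal drafting: ROI 50%
```

The sketch keeps strategic benefits next to the ROI figure rather than inside it, so they stay visible without inflating the financial number with estimates that are hard to defend.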

Here are a few ways to communicate and build on your successes:

Create compelling narratives around quantified results

Numbers alone rarely inspire action; executives and employees need stories that bring the data to life. When your sales team uses AI to cut proposal turnaround from 5 days to 2 hours, don't just report the metric. Share the story of how the team got there.
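
The number behind the story still has to hold up, so it helps to state the baseline. As a rough worked example, the improvement depends on how "5 days" is counted; the 8-hour business day and the 24-hour calendar day below are both assumptions.

$$
\text{reduction} = 1 - \frac{t_{\text{after}}}{t_{\text{before}}}
$$

$$
\text{Business days: } 1 - \frac{2}{5 \times 8} = 95\%, \qquad \frac{5 \times 8}{2} = 20\times \text{ faster}
$$

$$
\text{Calendar days: } 1 - \frac{2}{5 \times 24} \approx 98.3\%, \qquad \frac{5 \times 24}{2} = 60\times \text{ faster}
$$

The percentages look similar, but the speedup differs by a factor of three, so say which baseline you used.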

Set up regular "wins reporting" to maintain visibility as you scale. Monthly executive updates should highlight breakthrough applications, adoption trends, and ROI calculations that justify continued investment. Also use internal forums such as Slack channels, newsletters, and all-hands segments, where employees can see peers achieving results. Social proof drives adoption faster than top-down mandates.

Benchmark against industry standards

Partner with industry groups, consult analyst reports, or engage peer networks to understand how your AI maturity ranks against the rest of your market. Outpacing competitors on adoption velocity or ROI per use case validates your strategy, while trailing them shows where you need to accelerate.
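
If you can obtain comparable peer figures, a percentile rank is one simple way to express where you stand. This sketch assumes that higher values are better and that peers define each metric the same way you do. The `percentile_rank` helper, the metric names, the 50th-percentile cutoff, and all values are hypothetical.

```python
def percentile_rank(own: float, peers: list[float]) -> float:
    """Hypothetical helper: percent of peers below `own`, ties counted as half."""
    if not peers:
        raise ValueError("at least one peer value is required")
    below = sum(p < own for p in peers)
    ties = sum(p == own for p in peers)
    return 100 * (below + 0.5 * ties) / len(peers)


# Illustrative values only: metric -> (your value, peer values).
benchmarks = {
    "ROI per use case": (0.50, [0.20, 0.35, 0.50, 0.80]),
    "adoption velocity": (3.0, [2.0, 4.0, 5.0, 6.0]),  # assumed unit: points/month
}

for metric, (own, peers) in benchmarks.items():
    rank = percentile_rank(own, peers)
    # Assumption: ranking below the 50th percentile signals a gap to close.
    verdict = "on track" if rank >= 50 else "accelerate"
    print(f"{metric}: {rank:.1f} ({verdict})")
# ROI per use case: 62.5 (on track)
# adoption velocity: 25.0 (accelerate)
```

With only a handful of peers, one data point moves the rank considerably, so treat it as a directional signal.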

Establish feedback loops that capture qualitative insights alongside quantitative metrics. Survey users quarterly about what's working, what's frustrating, and what capabilities they wish existed. Their answers reveal which successful patterns to double down on and which approaches need course correction before they grow into enterprise-wide problems.
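
Comparing quarters is one way to catch those problems early. The sketch below assumes that free-text answers have already been tagged with themes, and it flags themes mentioned by a growing share of respondents. The function names, the question key, the theme labels, and the 10-point threshold are hypothetical.

```python
from collections import Counter


def theme_shares(responses: list[dict], question: str) -> dict[str, float]:
    """Hypothetical helper: fraction of respondents mentioning each theme."""
    # set() counts a theme at most once per respondent.
    counts = Counter(t for r in responses for t in set(r.get(question, [])))
    return {theme: n / len(responses) for theme, n in counts.items()}


def rising_themes(previous, current, question, min_increase=0.10):
    """Hypothetical helper: themes whose share grew by at least `min_increase`."""
    before = theme_shares(previous, question)
    after = theme_shares(current, question)
    # A theme absent last quarter is treated as having had a share of zero.
    return sorted(t for t, share in after.items()
                  if share - before.get(t, 0.0) >= min_increase)


# Illustrative, pre-tagged survey responses (assumed format).
q1 = [{"frustrating": ["slow approvals"]}, {"frustrating": ["inaccurate answers"]},
      {"frustrating": []}, {"frustrating": []}]
q2 = [{"frustrating": ["inaccurate answers"]}, {"frustrating": ["inaccurate answers"]},
      {"frustrating": ["slow approvals"]}, {"frustrating": []}]

print(rising_themes(q1, q2, "frustrating"))  # ['inaccurate answers']
```

Using shares rather than raw counts keeps quarters comparable as the user base grows. The same call on a "working" question would surface patterns worth reinforcing.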