Your AI transformation starts today
Chapter 06
Successful transformation begins with an accurate assessment of your current capabilities and a clear understanding of the path forward
Organizational readiness assessment
Before launching your first pilots, evaluate honestly where your organization stands. Use this matrix to score your readiness from 1 to 6 on each of eight critical dimensions, then add the scores (for a total between 8 and 48) to determine your optimal transformation path:
| Dimension | Building foundation (1-2) | Growing capability (3-4) | Transformation ready (5-6) | Your Score |
|---|---|---|---|---|
| Executive commitment | AI viewed as IT project | CEO interested; competing priorities | CEO championing; multi-year commitment | -- |
| Data infrastructure | Legacy systems; limited cloud | Hybrid cloud; basic DevOps | Cloud-native; strong engineering team | -- |
| Technical capabilities | Initiatives frequently stall | Mixed track record; moderate adoption | Proven success; high trust culture | -- |
| Change management | Departmental silos | Regular meetings; shared goals emerging | Integrated teams; aligned incentives | -- |
| Cross-functional collaboration | No AI experience; exploratory | Initial ML models in production | Integrated teams; aligned incentives | -- |
| AI/ML maturity | No AI experience; exploratory | Initial ML models in production | Multiple AI applications deployed | -- |
| Risk & compliance | Reactive; manual controls | Established program; regular audits | Proactive; automated controls | -- |
| Budget & resources | Project-based funding | Annual AI budget established | Multi-year investment secured | -- |
Scoring guide
- 30-48 points (High Readiness): Launch comprehensive transformation with multiple pilots across functions.
- 16-29 points (Moderate Readiness): Begin with 3-5 strategic pilots while addressing foundational gaps.
- 8-15 points (Building Readiness): Secure executive sponsorship and establish governance before launching 1-2 narrow pilots.
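If several teams complete the assessment, it can help to score them the same way. The scoring guide can be sketched as a few lines of Python. This is a minimal sketch, assuming the total is an unweighted sum of eight whole-number scores (which matches the 8-48 range) and treating any dimension scored 1-2 as a foundational gap. The function name `assess_readiness` and the example scores are hypothetical.

```python
# Dimension names come from the readiness matrix.
DIMENSIONS = (
    "Executive commitment",
    "Data infrastructure",
    "Technical capabilities",
    "Change management",
    "Cross-functional collaboration",
    "AI/ML maturity",
    "Risk & compliance",
    "Budget & resources",
)


def assess_readiness(scores):
    """Hypothetical helper: return (total, tier, gaps) for a dict of 1-6 scores."""
    if set(scores) != set(DIMENSIONS):
        raise ValueError("provide exactly one score per dimension")
    for name, score in scores.items():
        if score not in range(1, 7):
            raise ValueError(f"{name}: score must be a whole number from 1 to 6")

    # Assumption: every dimension carries equal weight.
    total = sum(scores.values())

    # Cutoffs follow the scoring guide: 30-48, 16-29, 8-15.
    if total >= 30:
        tier = "High Readiness"
    elif total >= 16:
        tier = "Moderate Readiness"
    else:
        tier = "Building Readiness"

    # Assumption: the "Building foundation" band (1-2) marks a foundational gap.
    gaps = [name for name in DIMENSIONS if scores[name] <= 2]
    return total, tier, gaps


# Hypothetical scores, listed in the same order as DIMENSIONS.
example = dict(zip(DIMENSIONS, [5, 2, 3, 3, 4, 2, 3, 4]))
total, tier, gaps = assess_readiness(example)
print(total, tier)  # 26 Moderate Readiness
print(gaps)  # ['Data infrastructure', 'AI/ML maturity']
```

Listing gaps alongside the total matters because a sum can hide weak spots. The High Readiness cutoff of 30 works out to an average of only 3.75 per dimension, so strong scores in some areas can offset a 1 or 2 elsewhere.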
The vision: Make AI your competitive advantage
Six months from now, your enterprise could look radically different: engineers shipping features 5x faster with AI pair programmers that understand your entire codebase, customer service teams resolving complex issues in minutes instead of days with AI agents that learn from every interaction, and financial analysts running sophisticated models that once required teams of quantitative experts.
But the real transformation goes deeper than task automation. AI-first organizations make better decisions faster, experiment continuously, and unlock insights buried in decades of institutional knowledge. They turn every employee into a power user and every process into an opportunity for innovation.
The question isn't whether AI will transform your industry; it's whether your company will lead that transformation.
Ready to begin your AI transformation?
Join enterprises like IG Group, Novo Nordisk, Cox Automotive, Palo Alto Networks, and Salesforce that are already transforming their operations with Claude.
Start building today
- Contact Anthropic's Sales team to discuss your specific use cases and implementation strategy
- Access Claude through our API, web interface, or Claude for Work to begin piloting with your teams
- Review our enterprise documentation and safety guidelines at docs.anthropic.com and our Trust Center
- Explore Claude Code to accelerate engineering workflows